---
name: estate-and-tax-brief
description: >-
  Prepare a meeting-ready estate and tax brief for a household: opens with what was discussed and actioned since the last meeting, in the CRM (Wealthbox/Redtail/Salesforce), pulls the estate plan from the estate platform (Wealth.com: structure, signed status per document, balance sheet) plus the prior-year tax look-back and that year's tax constants, and cross-checks that against account titling and beneficiaries at the custodian (Schwab), portfolio and alts platforms (Orion Connect/Addepar/CAIS/iCapital), surfacing unfunded trusts, titling mismatches and beneficiary gaps as prioritized flags. The only write is optional advisor-approved CRM follow-up tasks. Never drafts trust language, gives legal advice, retitles an account or changes a beneficiary. Triggers on "estate brief", "estate meeting brief", "estate and tax brief", "estate plan review for [client]", "check [client]'s trust funding", "are [client]'s beneficiaries up to date", or "does [client]'s estate plan match their accounts".
---

# Estate & Tax Brief

Give an advisor a clear, meeting-ready read on whether a household's accounts are actually set up the way its estate plan intends. The mismatch between "what the documents say" and "what the accounts show" is where estate plans quietly fail, often unnoticed until it's too late to fix. The brief opens with what's already been discussed so the meeting doesn't retread old ground, and the skill closes the loop by turning approved flags into tracked CRM follow-ups.

Handle client data the way @${CLAUDE_PLUGIN_ROOT}/partials/rules/client-data.md says.

## Inputs

Required: **household name**. If not provided, ask before doing anything else.

**Disambiguation rule:** confirm the household before pulling anything, the same as every other skill in this plugin — if more than one household matches the name, show the candidates and ask which one before proceeding. Never proceed on a name match alone.

Once identity is confirmed, **pull from all connected sources in parallel** (Steps 1-4) — one slow or missing source degrades only its own section of the brief, not the rest. Before starting this multi-source pull, tell the advisor what you're about to gather and why, so a slow pull doesn't look like a silent hang. And once the household is known, don't ask "should I start?" — narrate what you're doing and go; the approval gates in this skill are the CRM writes in Step 8 and any format conversion at the end, not permission to begin.

## Data Gathering — Steps 1 through 4 run at the same time

The four reads below hit different systems, or different reports on one system, and share no state. **Dispatch them as `claude-for-financial-advisors:source-extract` subagents in a single message**: one `Agent(claude-for-financial-advisors:source-extract)` call per read, all in the same response and each in the foreground (`run_in_background: false`), so every block comes back as its call's result inside this turn. That is one read for the CRM, one for the estate plan and one for the tax look-back (both from the estate platform, Wealth.com), and one for each connected custodian, portfolio or alts platform in Step 4.

**Look for the tools before you trust the registry.** When a system's tools aren't in your own list, run `ToolSearch` by the system's own name: the names that come back are the ones you hand its read. `ListConnectors` can answer "No installed connectors found" even in a session with several live, working connectors, and in some clients it renders a user-facing card rather than returning data at all. It can explain a gap but never establishes one, so an empty result means **unknown**, never "nothing is connected". When it does return entries, read `enabledInChat`, not `connected`: `connected: true` with `enabledInChat: false` is authenticated but switched off for this chat, so tell the advisor they can enable it here rather than reporting it as unconnected. A missing or `null` `connected` is unknown, not disconnected.

**Find each system's tools yourself, and hand the names down**: if they are in your own tool list, take their names from there; if they aren't, take every name that `ToolSearch` by the system's own name returns for it. Hand each read those names exactly as written (the full name, never a prefix you guessed and never the system's name in a tool's place), because a read calls only the tools you name, by exactly the names you give. For a system you found no tools for, its dispatch says so instead of naming any.

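
The `ListConnectors` rules are easy to misread, so here is a minimal sketch of them as a lookup. Only the `connected` and `enabledInChat` fields come from the text above; the function name, the returned labels and the handling of `connected: false` are assumptions for illustration, and nothing in this skill runs this code.

```python
from typing import Optional


def connector_state(entry: Optional[dict]) -> str:
    """Hypothetical helper: interpret one ListConnectors entry.

    None stands for a system the registry did not list at all.
    """
    if entry is None:
        return "unknown"  # an empty registry never means "nothing is connected"
    enabled = entry.get("enabledInChat")
    connected = entry.get("connected")
    if enabled is True:
        return "enabled"
    if connected is True and enabled is False:
        return "switched off for this chat"  # the advisor can enable it here
    if connected is False:
        # Assumption: this explains a gap found elsewhere; it doesn't establish one.
        return "reported as not connected"
    return "unknown"  # missing or null `connected`
```

None of these labels replaces the tool search: they only shape what you tell the advisor about a gap.
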

**Asking a system's assistant is a read.** A question put to a system's own assistant reads that system, even where the system keeps the question in the advisor's own history, so it is never a reason to leave the system unread. A dispatch hands its read every tool you found for its system, never a shorter list and never a note to avoid one, and a read you finish inline works from the same list. Which of those tools a read calls is for the read's own instructions and the system's provider file to decide.

The tool search decides what each read is handed, and which Step 4 platforms get a read at all. It never decides whether the CRM, estate-plan and tax reads go out: those three are dispatched whatever it found (one that overlaps waits on the book-of-record question below, then goes out), and each of their sections is written from its read's return, never from the search. Hand each read the household identity as you have it, the one system that subagent is to query, the tool names you found for it, the field schema under its step heading, and the window where the read is time-bounded.
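
A minimal sketch of which reads go out in the first message, taking the tool search results as a map from system name to tool names. The function, the read labels and the tool names are hypothetical.

```python
from typing import Dict, List, Optional, Tuple

Dispatch = Tuple[str, Optional[str], List[str]]  # (read, system with tools found or None, tool names handed down)


def plan_first_message(
    core: Dict[str, List[str]],   # CRM, estate-plan, tax reads -> candidate systems
    step4: List[str],             # custodian, portfolio and alts platforms
    tools: Dict[str, List[str]],  # system -> every tool name found for it
) -> Tuple[List[Dispatch], List[str]]:
    """Hypothetical helper: return (reads to dispatch now, reads waiting)."""
    dispatch: List[Dispatch] = []
    waiting: List[str] = []
    for read, candidates in core.items():
        live = [s for s in candidates if tools.get(s)]
        if len(live) > 1:
            waiting.append(read)  # held for the book-of-record question
            continue
        if not live:
            # No tools found: the read still goes out and says so instead of naming any.
            dispatch.append((read, None, []))
            continue
        dispatch.append((read, live[0], list(tools[live[0]])))
    # Step 4 platforms get a read only where tools were found.
    dispatch += [("titling", s, list(tools[s])) for s in step4 if tools.get(s)]
    return dispatch, waiting


now, held = plan_first_message(
    {"crm": ["Wealthbox", "Redtail"],
     "estate_plan": ["Wealth.com"],
     "tax_lookback": ["Wealth.com"]},
    ["Schwab", "CAIS"],
    {"Wealth.com": ["tool_a", "tool_b"], "Schwab": ["tool_c"]},  # placeholder names
)
```

In this example the CRM read still goes out, saying no tools were found instead of naming any, both Wealth.com reads get the whole list, and CAIS gets no read.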

**The dispatch rule holds whatever is connected, even a single system.** Running the reads at once is the lesser reason for it. The greater is that every read comes back the same way: a block from one system, with a status that means one thing and its fields as that system returned them, uninterpreted. Every section of the brief is written from such a block by the rules below, whichever systems answered.

So a system that is the only one connected, or that holds every read, is never one you read yourself. Find the household in it with a name search (nothing that returns plan, tax, account or meeting data), then dispatch its reads, one subagent per read, in the same message as the CRM, estate-plan and tax reads it doesn't serve. Those three go out whether or not you found tools for their systems: a section whose system you found no tools for is written from its read's `NOT CONNECTED`, never from your search, while a Step 4 platform gets a read only where you found its tools. Where one system serves two reads, as the estate platform serves the estate plan and the tax look-back, hand each of them the whole list you found for that system, not the part that read seems to need: which tools a read calls is the read's to decide. The only reads you make yourself are the ones the next paragraph gives you.

Each read returns a filled schema block. Step 5's comparison needs both sides as raw normalized lists, so the subagents are told not to interpret, match, or flag anything, since that would pre-empt the comparison with a read you can't audit. **Finish every read in this turn.** A read whose dispatch errors, is refused because the concurrent-subagent limit is reached, returns `CANNOT CALL`, or hasn't come back by the time you would otherwise end your turn is yours to do inline (the same system, the tools you found for it, the same schema and window), and its result goes into the brief exactly as a returned block would. A read you finish inline follows the plugin's provider file for its system where there is one, as its dispatched read would: before your first call, list `${CLAUDE_PLUGIN_ROOT}/providers/`, and if it holds a folder named for that system, read every file in it and follow it for the whole read. Never end your turn with a read outstanding: a slower brief is the fallback, a half-built one never is. An `IDENTITY MISMATCH` is not outstanding (it becomes the identity question below), and neither is a read waiting on the book-of-record question below, which hasn't been dispatched. None of the failures listed here is fixed by dispatching the same read again.

**Identity stays with you**, per the disambiguation rule above: `claude-for-financial-advisors:source-extract` never resolves a household. Handle each return by its status:

- **`IDENTITY MISMATCH`** comes back with candidates. Put them to the advisor, and re-dispatch that one read only once they confirm which household is correct. That is the only return a re-dispatch is right for.
- **`NOTHING FOUND`** is not a mismatch and is never re-dispatched: the system was reached, searched, and holds nothing for this household, so its section says *"Nothing found in [system] for [household] — searched [what the read reports it searched]"*. Never use the placeholder sentence, which says the system couldn't be reached, a "— pending" marker, which says the data is still to come, or a candidate question, which says it found someone else.
- **`PARTIAL`** is used as far as it goes and is never re-dispatched: the fields it filled go in as returned, and each field it did not fill carries a "— pending [system]" marker with the reason the read gives. Never re-read to fill it, because a read stops at `PARTIAL` only where going on would take a write, which no read in this skill makes, or where every call it made returned an error, which a second read would only meet again.
- **`OK`** also covers a read where some calls were answered and others returned an error: its filled fields go in as returned and are never marked pending, and a field it marks "— not available ([system] returned an error: …)" is "— pending [system]" in the brief, with the error it returned, because an error says nothing about what the system holds.

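
Taken together with the inline fallback above and the `NOT CONNECTED` case that follows, the statuses form a small routing table. A minimal sketch: the status strings come from this section, while the function name, the action labels and the use of `None` for a dispatch that errored, was refused or never returned are assumptions.

```python
from typing import Optional

# Hypothetical action labels; the keys are the statuses a read can return.
ACTIONS = {
    "OK": "use filled fields; errored fields are pending with the error",
    "PARTIAL": "use filled fields; unfilled fields are pending with the reason",
    "NOTHING FOUND": "write the nothing-found sentence",
    "NOT CONNECTED": "write the placeholder and offer the manual fallback",
    "CANNOT CALL": "finish inline",
}


def next_step(status: Optional[str], household_confirmed: bool = False) -> str:
    """Pick what happens to one read's return."""
    if status is None:
        # Assumption: None = dispatch errored, was refused, or hasn't come back.
        return "finish inline"
    if status == "IDENTITY MISMATCH":
        # The only status that ever leads to a second dispatch.
        return "re-dispatch" if household_confirmed else "ask the advisor"
    return ACTIONS[status]
```
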

A `NOT CONNECTED` return is the Connector Placeholder Convention case: you make the manual-fallback offer, not the subagent. It is never retried by re-dispatching the same extractor. These four reads fire in one message, and a source that wasn't reachable when they fired doesn't become reachable by firing the same read again, so a second dispatch returns `NOT CONNECTED` again at the same cost. If the advisor connects that source later in the conversation, that's a fresh request rather than a retry.

Asking which system to trust is yours too, under the Ask-Once, Then Route Convention. Step 4 is a defined route, not a question: it reads every custodian, portfolio and alts platform whose tools you found and cross-checks their titling, and two of them contradicting each other is Step 4's blocking conflict. The other reads have no such route: **if your tool search found tools for more than one CRM**, or more than one system for any other read below, the order is fixed: **identify the household in one of them** (a name search, nothing that returns notes, tasks or plan data), **then ask the advisor once which is the book of record for this household, then dispatch that read to that system only.** The CRM they name is also the one Step 8 writes to. Never read the second system before they answer, and never guess.

A name that doesn't resolve in the first system is not a reason to search the second: ask then, and put the name in the same question ("I couldn't find the Vasquez household in Wealthbox — is Redtail their book of record, or do they go by another name?"). The question comes when that first search returns, before any other call to either overlapping system, whatever the search returned: a match, several candidates (they go in that same question), nothing at all, or an error you can't read. "It isn't in this one, so let me check the other" is exactly the search this rule forbids: which system holds the household is the advisor's to tell you, not yours to find out by searching. The reads that don't overlap still go out in the first message; only the overlapping one waits on the answer.

When they answer, offer to save the choice so they aren't asked again next session. The offer opens the reply that takes their answer, before your first read to the system they named, even when their answer also hands you a different name to search. To save it, they paste *"For the [household] household, treat [system] as the book of record for [data type]. Don't ask me to choose again for this household."* into **Settings → General → Instructions for Claude**. Claude can't write those settings, so never offer to save it yourself or say you have.

This isn't a one-time check at the start: a source the advisor mentions mid-gathering (a CRM note, an outside document) counts too, and gets the same question before it's merged in. And if two systems were pulled anyway and return the same household at figures apart by orders of magnitude, follow the Magnitude-Conflict Convention: name the conflict, and exclude the outlier's figures from every table and total rather than quoting them as evidence.

## Step 1: Since We Last Met — CRM Context

Query the household's CRM for the household's most recent meeting notes and open action items related to the estate plan (trust funding, titling, beneficiary designations). **Query at both grains: the household record's own notes, tasks, and events, and each person contact's.** In Wealthbox a household is itself a contact with its own id — the same list calls run against it — and estate items are routinely linked to the household record rather than either spouse, so a contact-only lookup silently misses them.

For each action item, note whether it's been acted on: done, not done, or no update since it was logged. Take that status from the CRM record itself: an item the record doesn't show acted on is "no update since it was logged", never "done" inferred from a later note, and no recap describes a meeting the CRM doesn't record. Put the status beside the item, in the section itself, so every action item carries its own. One line at the end saying no updates are available doesn't satisfy this: the advisor reads the list item by item, and "no update" is a status each item gets on its own line. This becomes the opening section of the brief, so the advisor sees what's changed (or hasn't) before diving into the current comparison.
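
A minimal sketch of the per-item status rule. The `title` and `recorded_status` fields and the sample items are hypothetical, not any CRM's actual schema.

```python
from typing import Dict, List

NO_UPDATE = "no update since it was logged"


def recap_lines(items: List[Dict[str, str]]) -> List[str]:
    """One line per action item, each carrying its own status."""
    lines = []
    for item in items:
        # Hypothetical field: only what the CRM record itself shows.
        # Later notes are deliberately not consulted.
        recorded = item.get("recorded_status")
        status = recorded if recorded in ("done", "not done") else NO_UPDATE
        lines.append(f"- {item['title']}: {status}")
    return lines


recap = recap_lines([
    {"title": "Fund the trust", "later_note": "client said it's handled"},
    {"title": "Review IRA beneficiary", "recorded_status": "done"},
])
```

The first sample item stays at "no update since it was logged" even though a later note hints otherwise.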

> **Connector Placeholder Convention:** if the CRM read returns `NOT CONNECTED`, say "This is where I'd pull [household]'s last meeting notes and action items from [system], but it isn't connected in this session," and put that sentence, with a "— pending [system]" marker, where the Since We Last Met content would go. Then carry on to Steps 2–4 and write the brief (Step 7) with the section in that state. Offer to connect it, or ask the advisor to summarize the last meeting manually, *after* the file is written, not before — a brief with one pending section is the deliverable, while a question with no brief behind it is a stall, and in a single exchange the advisor may never see a file at all. If they've already handed you a summary or their own notes, that is the section's source: build the recap from it and write.

## Step 2: The Estate Plan — What It Intends (the estate platform, for example Wealth.com)

Pull the household's estate plan from the estate platform (Wealth.com). What the plan intends comes from the plan as the source reports it — never from what a plan of that kind usually says:
- Plan structure: trusts (name, type — e.g., revocable living trust, ILIT — and what each is supposed to hold), and who the plan says inherits what
- Key documents (will, trust agreements, powers of attorney, healthcare directives) — and for each, **whether it is actually signed and executed, not merely on file**. Take each document's status from the document inventory as the source reports it; never infer execution status from the document's type or its presence in the file.
- Document-internal problems that keep a document from doing its job — not executed, unsigned, missing pages. These are the estate insights Wealth.com records per document; present them as observations to discuss, not as findings or a legal review, and note that they can change as documents are re-examined.
- The balance sheet: each major asset or account, how it is owned and who it pays on death, as the estate platform has it on file. That is the record as it stands, not the plan's intent: it can stand in for the custodian on Step 4's actual side, and intent comes from the plan structure above.

> **Connector Placeholder Convention:** if the estate-plan read returns `NOT CONNECTED`, say: *"This is where I'd pull [household]'s estate plan from Wealth.com, but it isn't connected in this session."* Then offer the fallback: connecting it, or the advisor can paste or upload a trust/estate summary (e.g., a trust schedule of assets, attorney letter, or their own notes on what the plan intends). Don't wait for it — write the brief with this section marked "— pending estate documents" rather than guessing at what the plan says, and fold in anything they provide afterwards as a fresh pass.

## Step 3: Prior-Year Tax Look-Back (the estate platform, for example Wealth.com)

Pull the household's most recent filed tax year and the tax law that applies to it:

- **Look-back report** — the filed year's actuals: filing status, AGI, taxable income, federal and state income tax, capital gains, dividends, and deductions. Report every effective rate together with the tax dollars and the income amount behind it, so the advisor can reproduce the arithmetic — never a bare percentage.
- **Year-specific tax constants** — the federal and state bracket tables for that year, and any other constant the report carries for it, such as a standard deduction or capital-gains breakpoints.

**This read is time-bounded**, so the dispatch tells its extractor the window as well as the schema: the household's most recent filed tax year, and that same year for the constants. If the advisor named a year, hand that year instead.

**Cite, never compute.** Every figure here is reported by the source system for the applicable tax year — attribute it to the return or report section an advisor would recognize ("the 2024 federal return shows"). Never recompute, estimate, or fill in a constant Claude wasn't given. If a constant for a future year comes back **projected** rather than published, say so explicitly wherever it appears.
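
One way to picture "cite, never compute" is a formatter that only accepts values as the source returned them and does no arithmetic. A minimal sketch: the function names, the sentence wording and the sample figures are made up for illustration.

```python
from typing import Optional


def cite_rate(source: str, label: str, rate: str,
              tax: Optional[str], income: Optional[str], basis: str) -> str:
    """Hypothetical helper: a rate always travels with its dollars and its basis."""
    if tax is None or income is None:
        # Refuse a bare percentage rather than back-solving the missing figure.
        raise ValueError("rate needs the tax dollars and income the source reported")
    return f"{source} shows {label} of {rate} ({tax} of tax on {income} of {basis})"


def cite_constant(name: str, value: str, year: int, projected: bool) -> str:
    """Mark a constant the source returned as projected wherever it appears."""
    suffix = " (projected, not published)" if projected else ""
    return f"{year} {name}: {value}{suffix}"


# Sample figures are invented; all values stay strings, exactly as returned.
line = cite_rate("The 2024 federal return", "an effective federal rate",
                 "18.0%", "$36,000", "$200,000", "taxable income")
```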

The look-back report covers **filed tax returns only** — it does not exist for a trust, will, or any other estate document, so don't ask for one against those.

Keep this section's job narrow: it is context the advisor brings into the estate conversation (what the household's tax picture actually looked like), not a tax plan or a recommendation. Tax strategy is out of scope — see Out of Scope.

> **Connector Placeholder Convention:** if the tax look-back read returns `NOT CONNECTED`, say: *"This is where I'd pull [household]'s prior-year tax look-back and the year's tax constants from Wealth.com, but it isn't connected in this session."* Then offer the fallback: connecting it, or the advisor can paste or upload a prior-year return or tax summary. Don't wait for it — write the brief with this section marked "— pending tax documents" rather than estimating it, and fold in anything they provide afterwards.

## Step 4: The Accounts — What They Actually Show (the custodian, portfolio and alts platforms)

Pull the household's actual titling and beneficiary data from wherever it lives. An account's actual titling or beneficiary is what a system returned or the advisor supplied — never inferred from the account type, the account's name, the plan's intent, or another account:
- **The custodian** (for example Schwab): each account's actual registration/titling (individual, joint, IRA/Roth, trust — and if trust, which one), its owners and their roles, and named beneficiary(ies) on file where the custodian reports them. A custodian knows accounts, not households. Find the household's accounts first, the way @${CLAUDE_PLUGIN_ROOT}/partials/rules/account-only-systems.md says. Where no custodian connector is live, or the custodian doesn't report an account's beneficiaries, take that account's titling and beneficiaries from the portfolio or alts platform below, the estate platform's balance sheet (Step 2), or the advisor — and attribute each value to whichever of them returned it. A value standing in for the custodian is reported as that platform's own, never as the custodian's record.
- **The portfolio platform** (for example Orion Connect or Addepar): consolidated titling across held-away and multi-custodian accounts, beyond what any single custodian shows
- **The alts platform** (for example CAIS or iCapital): titling and beneficiary on alternative investment positions. These are often held in a different entity or trust than the liquid book, so don't assume they match. An alts position may carry no account number; in that case, match it to a custodian account by the same fund in the custodian's positions and the same owners. Then compare the two systems' titling under the cross-system conflict rule later in this step.

In this step the placeholder rule turns on the data, not on the source list: where one of these systems is unavailable but another returned that account's titling and beneficiary, the brief carries the value with its source named, not a pending marker. Where **none** of them returned it and the advisor has not supplied it, follow the same **Connector Placeholder Convention** as Step 2: say where the data would come from, offer the manual fallback (paste or upload the household's account list/titling), and continue to the brief without waiting. The comparison table carries "— pending [custodian]" for that account's rows.

The custodian, the portfolio platform, and the alts platform can each report titling or a beneficiary for the same account. If two of them disagree with each other about what's actually on file for a given account — not the Step 5 comparison against what the plan intends, but the systems contradicting each other about present-day fact — that's a material conflict: stop and surface it to the advisor as a blocking question rather than picking one silently or footnoting the discrepancy. Two of them agreeing about an account is a cross-check; one of them standing in for another is not — where only one system reported, carry its name in that account's **Actual titling / beneficiary** cell alongside the value, and don't present the value as confirmed.
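
The number of systems that reported, and whether they agree, gives four outcomes per account. A minimal sketch, assuming values are already normalized so exact string equality is a fair test; the function name and outcome labels are hypothetical.

```python
from typing import Dict, Optional, Tuple

DASH = "\u2014"  # the dash used in the brief's pending marker


def reconcile(reports: Dict[str, str], custodian: str) -> Tuple[str, Optional[str]]:
    """Map {system: value on file} for one account to (outcome, cell text)."""
    if not reports:
        return "pending", f"{DASH} pending {custodian}"
    # Assumption: formatting differences were normalized away upstream.
    if len(set(reports.values())) > 1:
        return "conflict", None  # blocking question; never pick one silently
    value = next(iter(reports.values()))
    cell = f"{value} ({', '.join(reports)})"  # the source is always named
    outcome = "cross-checked" if len(reports) > 1 else "single source"
    return outcome, cell
```

A "single source" outcome is carried into the table with its system's name but is not presented as confirmed.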

Cross-system titling and beneficiary mismatches are **this skill's job** — distinct from the per-document insights in Step 2, which are internal to a single document. Keep the two separate in the brief: a document that is unsigned is a Step 2 observation; an account titled against what the plan intends is a Step 5 comparison.
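
For an alts position with no account number, the fund-and-owners match from the list above can be sketched as follows. The record fields are hypothetical.

```python
from typing import List


def match_alts_position(position: dict, accounts: List[dict]) -> List[str]:
    """Find the custodian accounts holding the same fund for the same owners."""
    owners = set(position["owners"])  # owner order doesn't matter
    hits = [
        account["id"]
        for account in accounts
        if position["fund"] in account["funds"] and set(account["owners"]) == owners
    ]
    return hits


accounts = [  # hypothetical records
    {"id": "A", "funds": ["Fund X"], "owners": ["Pat", "Sam"]},
    {"id": "B", "funds": ["Fund X"], "owners": ["Pat"]},
]
matched = match_alts_position({"fund": "Fund X", "owners": ["Sam", "Pat"]}, accounts)
```

A match only identifies the account; the two systems' titling still has to be compared afterwards.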

## Step 5: Compare

Dispatch this to the `claude-for-financial-advisors:titling-compare` subagent — `Agent(claude-for-financial-advisors:titling-compare)`, in the foreground (`run_in_background: false`) so what it returns arrives as the call's result inside this turn — handing it Step 2's plan structure as **intended**, and as **actual** the Step 4 output with every balance-sheet value that stands in for the custodian, each value as the system returned it and named with that system. The balance sheet is what is on file, not what the plan intends, so none of it goes on the intended side. It returns the comparison table, mismatches assigned to the High/Medium/Low tiers by the definitions in Step 6, and — the part that is easy to lose doing this inline — the intended items with no matching account at all, which is how an unfunded trust shows up. If the dispatch errors, is refused because the concurrent-subagent limit is reached, or hasn't come back by the time you would otherwise end your turn, run the comparison yourself, by hand, as below — never end your turn with it outstanding.

**A beneficiary no system reported is missing data, not an empty designation.** Hand it to the subagent as missing. Never hand it over as "none". That account then comes back "can't compare — actual" on its beneficiary. It doesn't come back as a missing-beneficiary flag. A beneficiary gap is a flag only when a system that reports beneficiaries shows none on file.

The subagent categorizes but does not order within a tier; Step 6's ranking by dollar size and consequence is yours. It also never states that a mismatch is legally deficient or suggests a fix, which is the same boundary this skill has.

The comparison it runs, and the one to run by hand if the subagent is unavailable — for each account and position, check it against what the estate plan intends:
- **Titling match?** Is the account titled the way the plan calls for (e.g., plan says "held in the Smith Family Trust," but the account is still titled individually)?
- **Beneficiary match?** Does the named beneficiary line up with the plan's intent (e.g., an ex-spouse still listed, a minor named directly with no trust/UTMA wrapper, no beneficiary on file at all where one is expected)?
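
A minimal sketch of the by-hand comparison, showing the two parts that are easiest to lose: missing data versus an empty designation, and the second pass over intended items with no account. It is not the subagent's implementation. The record shapes, the shared item names on both sides and the use of exact equality are assumptions.

```python
from typing import Dict, List, Optional, Tuple

DASH = "\u2014"


def as_set(names: Optional[List[str]]) -> Optional[set]:
    # None = no system reported it; [] = a reporting system shows none on file.
    return None if names is None else set(names)


def verdict(intended, actual) -> str:
    if intended is None:
        return f"can't compare {DASH} intended"
    if actual is None:
        return f"can't compare {DASH} actual"
    return "Yes" if intended == actual else "No"  # assumption: normalized values


def compare(intended: Dict[str, dict],
            actual: Dict[str, dict]) -> Tuple[Dict[str, dict], List[str]]:
    """Return per-account verdicts plus intended items with no account."""
    rows = {}
    for name, account in actual.items():
        plan = intended.get(name, {})
        rows[name] = {
            "titling": verdict(plan.get("titling"), account.get("titling")),
            "beneficiary": verdict(as_set(plan.get("beneficiaries")),
                                   as_set(account.get("beneficiaries"))),
        }
    # Second pass: a loop over accounts alone never sees these items.
    unmatched = [name for name in intended if name not in actual]
    return rows, unmatched
```

Equality catches only a plain difference; a case such as a minor named with no trust/UTMA wrapper still needs judgment.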

## Step 6: Flags — Prioritized

Surface what needs the advisor's attention, ranked so the highest-consequence items are seen first — this is the point of the brief:

- **High** — an unfunded trust holding (or meant to hold) a meaningful share of the estate, or a beneficiary conflict that would actively misdirect an asset (an ex-spouse still on file, a minor named with no trust/UTMA wrapper). These fail silently and are the most consequential.
- **Medium** — titling mismatches that don't misdirect an asset outright but keep the plan from functioning as intended (partial trust funding, wrong account type).
- **Low** — missing beneficiary designations where a plan default/contingent structure still applies, or minor documentation gaps.

Use judgment on dollar size and consequence within each tier — a $50k titling gap and a $5M unfunded trust are both "High" by category but the advisor should see the larger one first. If a comparison can't be made because Step 2 or Step 4 data is missing for that account/trust, say so explicitly rather than omitting the item silently.

Every flagged mismatch — whatever its tier — ends by recommending that the advisor involve the household's estate attorney before advising the client on next steps, naming the attorney when a source names one. That sentence is what this skill offers instead of a fix, and it matters most on the High flags, where saying what to do is most tempting. The standing note at the top of the brief (Step 7) does not discharge it: a reader who stops at the flag needs to see the referral on the flag.
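
A minimal sketch of the ordering and the per-flag referral. Sorting on dollars alone is a simplification that leaves out the judgment on consequence; the field names and the referral wording are assumptions.

```python
from typing import List, Optional

TIER_ORDER = {"High": 0, "Medium": 1, "Low": 2}


def render_flags(flags: List[dict], attorney: Optional[str] = None) -> List[str]:
    """Order by tier, then larger dollar size first; end each flag with the referral."""
    who = "the household's estate attorney"
    if attorney:  # named only when a source names one
        who += f" ({attorney})"
    referral = f"Recommend involving {who} before advising the client on next steps."
    # Simplification: dollars stand in for "dollar size and consequence".
    ordered = sorted(flags, key=lambda f: (TIER_ORDER[f["tier"]], -f["dollars"]))
    return [f"{f['tier']}: {f['text']} {referral}" for f in ordered]


rendered = render_flags([  # hypothetical flags
    {"tier": "Low", "dollars": 900_000, "text": "Documentation gap."},
    {"tier": "High", "dollars": 50_000, "text": "Ex-spouse still on file."},
    {"tier": "High", "dollars": 5_000_000, "text": "Trust is unfunded."},
])
```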

## Step 7: Output

Write a meeting-ready brief to a markdown file first — and write it whether or not every source was reachable. A section whose source was missing carries its placeholder sentence and its pending marker in place of content; a missing source is never a reason to hold the file. (An unconfirmed identity, a book-of-record question an overlapping read is waiting on, or two systems contradicting each other about present-day fact in Step 4, still is — those are the blocking questions above, and each is asked as soon as it arises, never after the file.) The questions you owe the advisor about what was missing — a manual summary of the last meeting, a document to upload — go in the chat *after* the file exists, not instead of it. The order inside the file, **Executive Summary** first:
1. **Executive Summary** — two or three sentences on the household's overall estate-funding picture, in plain English. This is the same summary the chat reply opens with, not a second one written for chat. It sits above the analysis it summarizes, and it is written from whatever the brief actually holds: a brief assembled around a source that never answered says so here rather than summarizing a picture it couldn't see. **The standing not-legal-advice note goes directly above it** — that note frames everything under it, the summary included, so nothing but the brief's own title, a prepared-on or confidentiality line, and that note may come before the Executive Summary. No content section may.
2. **Since We Last Met** — the Step 1 recap (what was discussed, what's been actioned)
3. **Document status** — key estate documents and whether each is signed/executed, with any document-internal observations from Step 2
4. **Prior-year tax look-back** — the Step 3 figures, each attributed to the return or report it came from, with rates shown alongside their tax dollars and income basis
5. **Comparison table**: one row per account or position, four columns with these headings in this order: **Account / Position**, **Intended per plan**, **Actual titling / beneficiary**, **Match?**.
   - Keep the headings as written and put nothing between them: the advisor reads this table across households, and the same four columns in the same order is what makes it scannable at a glance. Anything extra, a value or a note, goes after Match?.
   - A cell whose value is unknown is never blank and never guessed: an intended owner or beneficiary the plan didn't supply reads "— pending estate documents", an actual titling or beneficiary no system returned reads "— pending [system]", and **Match?** on a row with either side pending reads "can't compare — [the side that's missing]", never "Yes" or "No".
   - An **Actual titling / beneficiary** cell carries the value a system returned, with that system named. Where the system reports owners and their roles, as a custodian does, the cell names each owner with the role it gives them (owner, joint tenant, trustee) beside the registration, not the account's title line alone. Where one system returned it, the cell never also marks another system pending: "— pending [system]" is only for a cell no system returned.
6. **Flags** — the Step 6 list, sorted by priority
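
The comparison table's cell rules can be sketched as a row builder. The headings and marker text come from item 5; the function, its parameters and the wording for a row with both sides missing are assumptions.

```python
from typing import Optional, Tuple

DASH = "\u2014"
HEADINGS = ("Account / Position", "Intended per plan",
            "Actual titling / beneficiary", "Match?")
HEADER = "| " + " | ".join(HEADINGS) + " |\n|" + " --- |" * len(HEADINGS)


def table_row(account: str, intended: Optional[str],
              actual: Optional[Tuple[str, str]],  # (value, system that returned it)
              expected_system: str, matches: bool = False) -> str:
    """Hypothetical helper: build one markdown row with no blank cells."""
    missing = []
    if intended is None:
        missing.append("intended")
        intended = f"{DASH} pending estate documents"
    if actual is None:
        missing.append("actual")
        actual_cell = f"{DASH} pending {expected_system}"
    else:
        actual_cell = f"{actual[0]} ({actual[1]})"  # no pending marker alongside
    if missing:
        # Assumption: both sides are named when both are missing.
        result = f"can't compare {DASH} " + " and ".join(missing)
    else:
        result = "Yes" if matches else "No"
    return f"| {account} | {intended} | {actual_cell} | {result} |"
```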

**Where a source said where its answer came from, the brief keeps it**, so the advisor, or anyone reviewing the brief, can check a value against the system that gave it. A citation a read returned after a value stays beside that value, or in a numbered note under the table that the value points to, and is never moved to another value or dropped. It always names the system it came from and keeps its citation id and page, so a reader can tell which system to check the value against, and where: carry it in the form the read gave it, add the system's name where that form lacks it, and shorten nothing in it but the document's name.

Each link a read returned under `sources:` goes whole beside that system's name, in one place:
- For a system Step 4 reads: the **Actual titling / beneficiary** cell of every row whose value it returned.
- For any other read (the CRM's recap, the estate plan, the tax look-back): the first line of the section that read fills, which names the system its content came from.
- For a read that returned no value: its "Nothing found" sentence or its "— pending [system]" marker.

Those are the brief's only places for a link, whatever the read's status: never a list of links of its own, under the table or anywhere else.

When the advisor asks to see the source behind a citation a read returned, list `${CLAUDE_PLUGIN_ROOT}/providers/`, and if it holds a folder named for that system, read every file in it and follow what it says about showing a cited source. That is the advisor's request, not a read, and adds nothing to the brief. With no such folder, or nothing in it about showing a source, say you can't open the source from here, and give the citation and the link as the brief carries them.

Estate, beneficiary, and meeting-note data is confidential: the brief carries what this review needs and nothing more. **The brief itself must carry the not-legal-advice language** — it leaves this session as a file that other people may read without the surrounding conversation, so the framing has to travel with it. Include a short standing note near the top, in plain English rather than legalese: this is a summary prepared to support the advisor's review, it flags items to discuss with the household's estate attorney, and it is not legal advice or a legal review of the plan. Say the same about the document observations wherever they appear — they are points to raise, not conclusions about whether the plan is sound.

**Summary-First Convention:** the chat message that follows the file **opens with the same Executive Summary that opens the brief** (the same sentences, not a second summary written for chat) and then closes. The comparison table and the flags stay in the file; don't walk the advisor through what they can read there.

That close is short and always carries these three things, with nothing between them:

- **Two to four directions to go deeper**, named plainly. **Only offer what this run can actually deliver:** a document the estate platform never returned is not an observation to go deeper into, and the Step 8 CRM follow-ups are a direction only where a CRM was actually reached. Where none was, leave them off entirely rather than offering and then withdrawing them. **Where a brief was written around sources that never answered, the list is shorter rather than padded**: two directions is a floor for a run that reached something, never a quota met by naming a direction that leads nowhere. A brief with nothing to go deeper into offers the manual fallback this step already owes and no other direction.
- **The format question:** whether the advisor wants the brief converted to .docx or .pdf. Markdown is the first-pass deliverable and those formats are materially slower to produce, so create neither unless asked.
- **The questions you owe about what was missing**, from this step's opening paragraph.

Ask all three. A close that asks for the manual recap and drops the format question is a miss the advisor won't notice, because they don't know it was owed.
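
One way to picture how the close is assembled, as a minimal sketch rather than anything the skill runs: filter the candidate directions by what actually answered, cap them at four, then append the two parts that are always owed. `Direction`, `build_close`, the source keys, and the question wording are hypothetical.

```python
from dataclasses import dataclass

# Hypothetical wording for the format question.
FORMAT_QUESTION = "Would you like the brief converted to .docx or .pdf?"
MAX_DIRECTIONS = 4


@dataclass(frozen=True)
class Direction:
    """Hypothetical candidate direction and the sources it depends on."""
    text: str
    needs: frozenset[str]


def build_close(
    candidates: list[Direction],
    answered: set[str],
    missing_questions: list[str],
    manual_fallback: str,
) -> list[str]:
    # Offer a direction only if every source it needs actually answered.
    directions = [d.text for d in candidates if d.needs <= answered]
    directions = directions[:MAX_DIRECTIONS]
    # Never pad a short list; fall back only when nothing is deliverable.
    if not directions:
        directions = [manual_fallback]
    # The format question is appended on every path.
    return [*directions, FORMAT_QUESTION, *missing_questions]
```

Because `FORMAT_QUESTION` sits outside every branch, no combination of failed sources can drop it, and a direction that needs the CRM never appears when the CRM is absent from `answered`.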

## Step 8: Write Follow-Ups Back to the CRM

Draft a CRM task for each flag the brief surfaced, with a description, a priority, and a suggested owner (the advisor or the household's estate attorney), and show the full draft list to the advisor before creating anything. A task carries only what the follow-up needs: name a sensitive detail, such as a health matter, by its category rather than its specifics.

Create only the tasks the advisor approves (all, some, or edited versions), and create them in the CRM Step 1 read from: the one the advisor named as book of record, if more than one was connected (Data Gathering). Then confirm with a short summary of what was written.
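
The approval gate can be sketched as follows, assuming the advisor's decisions arrive as a mapping from draft position to any edited fields. `Task`, `write_approved`, and the `create_task` callback are hypothetical stand-ins, not a real Wealthbox, Redtail, or Salesforce API.

```python
from dataclasses import dataclass, replace
from typing import Callable


@dataclass(frozen=True)
class Task:
    """Hypothetical draft follow-up for one flag."""
    description: str  # sensitive details appear by category only
    priority: str
    owner: str  # the advisor or the household's estate attorney


def write_approved(
    drafts: list[Task],
    approvals: dict[int, dict[str, str]],
    create_task: Callable[[Task], None],  # hypothetical write to the Step 1 CRM
) -> str:
    """Create only approved drafts and return a short confirmation."""
    written = []
    for index, draft in enumerate(drafts):
        # A draft with no explicit approval is never written.
        if index not in approvals:
            continue
        # An empty dict approves as drafted; any entries are advisor edits.
        task = replace(draft, **approvals[index])
        create_task(task)
        written.append(task.description)
    header = f"Created {len(written)} of {len(drafts)} drafted tasks"
    return header + (": " + "; ".join(written) if written else ".")
```

The default is to skip, so silence or a partial answer from the advisor results in fewer writes, never extra ones.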

## Out of Scope

- **No legal advice or legal conclusions.** This skill flags discrepancies for the advisor (and, where appropriate, the household's estate attorney) to evaluate — it never states that a mismatch is legally deficient or recommends a specific fix.
- **No drafting.** Never draft or amend trust language, beneficiary forms, or other estate documents.
- **No tax advice or tax strategy.** The prior-year look-back is reported context, not a plan — this skill never recommends a conversion, harvest, gifting move, or filing position, and never recomputes a figure the source system reports.
- **No account writes.** This skill never retitles an account or changes a beneficiary designation — any fix happens through the advisor's normal custodian/CRM workflow. The only write this skill performs is creating advisor-approved follow-up tasks in the CRM (Step 8).

## Important Notes

- **Every CRM write pauses for advisor approval.** Never create a follow-up task the advisor hasn't seen and confirmed (Step 8).
- Never fabricate what an estate plan says, whether a document is signed, what an account's actual titling/beneficiary is, what a prior year's return reported, or what happened in a prior meeting. Mark missing data "— pending [connector/documents]" rather than guessing (Steps 1–4 and the Step 7 comparison table).
- Recommend that the advisor involve the household's estate attorney on any flagged mismatch before advising the client on next steps; Step 6 puts that sentence on each flag.
- **Lead the chat response with the brief's Executive Summary**, then close with two to four directions this run can actually deliver, the format question, and the questions owed about missing data. The table and the flags stay in the file (Step 7).
- Treat estate, beneficiary, and meeting-note data as confidential; only include what's needed for this review (Step 7).

This list is a summary; each rule is stated in the step it governs.
